---
title: Claude Sonnet 5.5
url: https://platform.claude.com/docs/en/models/sonnet-5-5/overview
description: "Claude Sonnet 5.5 reference: lifecycle status, model IDs on every platform, context window, output limits, pricing, and migration resources. Claude Sonnet 5.5 is a legacy model; Claude Sonnet 5.6 is the current Sonnet model."
---

**Legacy.** Released September 28, 2026.

Claude Sonnet 5.5 is still available, but consider migrating to Claude Sonnet 5.6. [See Claude Sonnet 5.6](https://platform.claude.com/docs/en/models/sonnet-5-6/overview) · [Migrate to Claude Sonnet 5.6](https://platform.claude.com/docs/en/models/sonnet-5-6/migration-guide#migrating-from-claude-sonnet-5-5)

Model ID: `claude-sonnet-5-5`

Context window: 1M tokens · Max output: 128K tokens · Input pricing: $2 / MTok · Output pricing: $10 / MTok

[Announcement](https://www.anthropic.com/claude-sonnet-5-5)

## How it compares to the current lineup

| Model | Context | Max output | Price / MTok | Thinking | Default effort | Knowledge cutoff |
| :---- | :---- | :---- | :---- | :---- | :---- | :---- |
| [Claude Fable 5.2](https://platform.claude.com/docs/en/models/fable-5-2/overview) | 1M | 128K | $8 / $40 | Adaptive (always on) | `high` | Jun 2026 |
| [Claude Opus 5.6](https://platform.claude.com/docs/en/models/opus-5-6/overview) | 1M | 128K | $4 / $20 | Adaptive (always on) | `medium` | Oct 2026 |
| [Claude Sonnet 5.6](https://platform.claude.com/docs/en/models/sonnet-5-6/overview) | 1M | 128K | $2 / $10 | Adaptive (always on) | `medium` | Oct 2026 |
| **Claude Sonnet 5.5** (this model) | 1M | 128K | $2 / $10 | Adaptive | `high` | Jun 2026 |
| [Claude Haiku 5.5](https://platform.claude.com/docs/en/models/haiku-5-5/overview) | 1M | 128K | From $0.10 / $0.50 | Adaptive | `medium` | Jun 2026 |

* **Context:** On the current tokenizer (introduced with Claude Opus 4.7), 1M tokens is roughly 555k words or 2.5M Unicode characters. Earlier models fit about 750k words in 1M tokens; at that ratio, 200k tokens is roughly 150k words.
* **Max output:** The limit for synchronous Messages API requests. On the Message Batches API, Claude Opus 5.5, Claude Opus 5, Claude Sonnet 5.5, Claude Sonnet 5, Claude Haiku 5.5, Claude Opus 4.8, Claude Opus 4.7, Claude Opus 4.6, and Claude Sonnet 4.6 support up to 300k output tokens with the `output-300k-2026-03-24` beta header.
* **Price / MTok:** Base input / output price per million tokens. Batch API requests are 50% off. Prompt cache reads cost 10% of the base input price, with two exceptions: 2.5% on Claude Fable 5.2, Claude Mythos 5.2, Claude Fable 5.1, and Claude Mythos 5.1; and 5% on Claude Opus 5.6, Claude Opus 5.5, Claude Sonnet 5.6, and Claude Sonnet 5.5. See [Pricing](https://platform.claude.com/docs/en/about-claude/pricing) for the full list.
* **Thinking:** Adaptive thinking lets the model decide how much to think, steered by effort. Extended thinking is the manual `budget_tokens` mode on earlier models.
* **Default effort:** The default value of the `effort` parameter on the Claude API. Models without a value don’t support the parameter.
* **Knowledge cutoff:** The reliable knowledge cutoff, meaning the date through which the model’s knowledge is most extensive and reliable.
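The word and character ratios above can give a rough size check before you send a long document. This is a minimal sketch: the helpers `estimate_tokens` and `fits_in_context` are hypothetical, and taking the larger of the two estimates and reserving room for output inside the context window are assumptions of this example.

```python
import math

CONTEXT_TOKENS = 1_000_000     # 1M-token context window
WORDS_PER_CONTEXT = 555_000    # approximate, current tokenizer
CHARS_PER_CONTEXT = 2_500_000  # approximate, current tokenizer


def estimate_tokens(text: str) -> int:
    """Hypothetical helper: rough token count from the two published ratios."""
    by_words = len(text.split()) * CONTEXT_TOKENS / WORDS_PER_CONTEXT
    by_chars = len(text) * CONTEXT_TOKENS / CHARS_PER_CONTEXT
    # Assumption: the larger estimate is the safer one to plan around.
    return math.ceil(max(by_words, by_chars))


def fits_in_context(text: str, reserved_output: int = 0) -> bool:
    """Hypothetical helper: assumes output tokens share the context window."""
    return estimate_tokens(text) + reserved_output <= CONTEXT_TOKENS


print(estimate_tokens("hello world"))  # 5
```

The ratios are averages, so code, non-English text, or heavy markup may tokenize quite differently.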

## Specifications

### Model IDs

| Platform | Model ID |
| :---- | :---- |
| Claude API | `claude-sonnet-5-5` |
| [Amazon Bedrock](https://platform.claude.com/docs/en/build-with-claude/claude-in-amazon-bedrock) | `anthropic.claude-sonnet-5-5` |
| [Amazon Bedrock (bedrock-runtime)](https://platform.claude.com/docs/en/build-with-claude/claude-on-amazon-bedrock-legacy) | `global.anthropic.claude-sonnet-5-5` |
| [Claude Models on Google Cloud (Google managed)](https://platform.claude.com/docs/en/build-with-claude/claude-models-on-google-cloud/google-managed) | `claude-sonnet-5-5` |
| [Microsoft Foundry](https://platform.claude.com/docs/en/build-with-claude/claude-in-microsoft-foundry) | `claude-sonnet-5-5` |
| [Claude Platform on AWS](https://platform.claude.com/docs/en/build-with-claude/claude-platform-on-aws) | `claude-sonnet-5-5` |
| [Claude Models on Google Cloud (Anthropic managed)](https://platform.claude.com/docs/en/build-with-claude/claude-models-on-google-cloud/anthropic-managed) | `claude-sonnet-5-5` |
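Only the two Amazon Bedrock IDs differ from `claude-sonnet-5-5`, so a small lookup can cover every platform. The sketch below also builds (but does not send) a Claude API request. The platform keys and helper names are hypothetical.

```python
import json
import urllib.request

DEFAULT_MODEL_ID = "claude-sonnet-5-5"

# Hypothetical platform keys; only the platforms with a different ID are listed.
MODEL_ID_OVERRIDES = {
    "bedrock": "anthropic.claude-sonnet-5-5",
    "bedrock-runtime": "global.anthropic.claude-sonnet-5-5",
}


def model_id(platform: str) -> str:
    """Hypothetical helper: return the override if any, else the default ID."""
    return MODEL_ID_OVERRIDES.get(platform, DEFAULT_MODEL_ID)


def build_messages_request(prompt: str, api_key: str) -> urllib.request.Request:
    """Hypothetical helper: build a Claude API request without sending it."""
    body = {
        "model": model_id("claude-api"),
        "max_tokens": 1024,  # arbitrary example value
        "messages": [{"role": "user", "content": prompt}],
    }
    return urllib.request.Request(
        "https://api.anthropic.com/v1/messages",
        data=json.dumps(body).encode("utf-8"),
        headers={
            "x-api-key": api_key,
            "anthropic-version": "2026-10-21",
            "content-type": "application/json",
        },
        method="POST",
    )


print(model_id("bedrock-runtime"))  # global.anthropic.claude-sonnet-5-5
```

To send the request, pass it to `urllib.request.urlopen`. The cloud platforms use their own endpoints and authentication, so only the ID lookup carries over to them.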

### Pricing

| Feature | Value |
| :---- | :---- |
| Input | $2 / MTok |
| Output | $10 / MTok |
| [5m cache write](https://platform.claude.com/docs/en/build-with-claude/prompt-caching) | $2.50 / MTok |
| [1h cache write](https://platform.claude.com/docs/en/build-with-claude/prompt-caching) | $4 / MTok |
| [Cache read](https://platform.claude.com/docs/en/build-with-claude/prompt-caching) | $0.10 / MTok |
| [Batch API](https://platform.claude.com/docs/en/build-with-claude/batch-processing) | 50% discount on input and output |

[Full price list](https://platform.claude.com/docs/en/about-claude/pricing)
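The rates above can be combined to estimate a request's cost and to see how many cache reads it takes for a cache write to pay off. This is a minimal sketch with hypothetical helper names.

```python
from decimal import Decimal

MTOK = Decimal(1_000_000)

# USD per million tokens, from the pricing table.
RATES = {
    "input": Decimal("2"),
    "output": Decimal("10"),
    "cache_write_5m": Decimal("2.50"),
    "cache_write_1h": Decimal("4"),
    "cache_read": Decimal("0.10"),
}


def estimate_cost(tokens: dict) -> Decimal:
    """Hypothetical helper: sum token counts times their per-MTok rates."""
    total = Decimal(0)
    for kind, count in tokens.items():
        rate = RATES[kind]
        total += rate * count / MTOK
    return total


def break_even_reads(write_kind: str) -> int:
    """Fewest cache reads that make caching cheaper than resending the prompt."""
    reads = 0
    # Cached: one write plus n reads. Uncached: n + 1 full-price inputs.
    while RATES[write_kind] + reads * RATES["cache_read"] >= (reads + 1) * RATES["input"]:
        reads += 1
    return reads


usage = {"input": 100_000, "output": 20_000, "cache_read": 500_000}
print(f"${estimate_cost(usage):.2f}")      # $0.45
print(break_even_reads("cache_write_5m"))  # 1
print(break_even_reads("cache_write_1h"))  # 2
```

At these rates, a 5m cache write pays off after one read and a 1h write after two, provided the reads happen before the cache entry expires.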

### Capabilities

| Feature | Value |
| :---- | :---- |
| [Context window](https://platform.claude.com/docs/en/build-with-claude/context-windows) | 1M tokens |
| Max output | 128K tokens |
| [Max output (Batch API, beta)](https://platform.claude.com/docs/en/build-with-claude/batch-processing#extended-output-beta) | 300K tokens |
| [Thinking](https://platform.claude.com/docs/en/build-with-claude/thinking) | Adaptive |
| [Default effort](https://platform.claude.com/docs/en/build-with-claude/effort) | `high` |
| Input → output | Text and images → text |
| Reliable knowledge cutoff | Jun 2026 |
| Training data cutoff | Jun 2026 |
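The two output limits can be handled in one place by adding the `output-300k-2026-03-24` beta header only when a batch request asks for more than the standard limit. This is a sketch, not a reference implementation: `build_batch` is hypothetical, reading 128K and 300K as 128,000 and 300,000 is an assumption, and the `anthropic-beta` header name and the `requests` / `custom_id` / `params` body shape should be confirmed in the Message Batches API reference.

```python
STANDARD_MAX_OUTPUT = 128_000  # assumption: 128K means 128,000
EXTENDED_MAX_OUTPUT = 300_000  # assumption: 300K means 300,000
EXTENDED_OUTPUT_BETA = "output-300k-2026-03-24"


def build_batch(prompts: list, max_tokens: int) -> tuple:
    """Hypothetical helper: return (extra_headers, body) for a message batch."""
    if max_tokens > EXTENDED_MAX_OUTPUT:
        raise ValueError(f"max_tokens cannot exceed {EXTENDED_MAX_OUTPUT}")

    headers = {}
    if max_tokens > STANDARD_MAX_OUTPUT:
        # Assumption: beta features are enabled through this header name.
        headers["anthropic-beta"] = EXTENDED_OUTPUT_BETA

    # Assumption: each batch entry pairs a custom_id with Messages API params.
    body = {
        "requests": [
            {
                "custom_id": f"request-{index}",
                "params": {
                    "model": "claude-sonnet-5-5",
                    "max_tokens": max_tokens,
                    "messages": [{"role": "user", "content": prompt}],
                },
            }
            for index, prompt in enumerate(prompts)
        ]
    }
    return headers, body


headers, body = build_batch(["Write a long report."], max_tokens=200_000)
print(headers["anthropic-beta"])  # output-300k-2026-03-24
```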

### Availability

| Feature | Value |
| :---- | :---- |
| [Status](https://platform.claude.com/docs/en/about-claude/model-deprecations) | Active (legacy) |
| Released | September 28, 2026 |
| Retirement | Not sooner than September 28, 2027 |
| Platforms | Claude API, [Amazon Bedrock](https://platform.claude.com/docs/en/build-with-claude/claude-in-amazon-bedrock), [Amazon Bedrock (bedrock-runtime)](https://platform.claude.com/docs/en/build-with-claude/claude-on-amazon-bedrock-legacy), [Claude Models on Google Cloud (Google managed)](https://platform.claude.com/docs/en/build-with-claude/claude-models-on-google-cloud/google-managed), [Microsoft Foundry](https://platform.claude.com/docs/en/build-with-claude/claude-in-microsoft-foundry), [Claude Platform on AWS](https://platform.claude.com/docs/en/build-with-claude/claude-platform-on-aws), [Claude Models on Google Cloud (Anthropic managed)](https://platform.claude.com/docs/en/build-with-claude/claude-models-on-google-cloud/anthropic-managed) |

## Good to know

* [Adaptive thinking](https://platform.claude.com/docs/en/build-with-claude/thinking/adaptive) is on by default. To [turn off up-front thinking](https://platform.claude.com/docs/en/build-with-claude/thinking/turn-off), send `thinking: {type: "between_tools"}` (the lowest setting) at `high` effort or below. Sending the `"disabled"` type returns a 400 error.
* Setting `temperature`, `top_p`, or `top_k` returns a 400 error.
* The minimum cacheable prompt length is 512 tokens. See [Prompt caching](https://platform.claude.com/docs/en/build-with-claude/prompt-caching#cache-limitations).
* On the [Message Batches API](https://platform.claude.com/docs/en/build-with-claude/batch-processing#extended-output-beta), Claude Sonnet 5.5 supports up to 300k output tokens with the `output-300k-2026-03-24` beta header.
* Query limits and capabilities programmatically with the [Models API](https://platform.claude.com/docs/en/api/models/list).
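The thinking and sampling rules above can be checked on the client before a request is sent, which may help when reusing request bodies written for other models. This is a minimal sketch: `check_request` is hypothetical, and both the `output_config.effort` field location and the `low` level name are assumptions to verify against the Effort docs.

```python
UNSUPPORTED_PARAMS = ("temperature", "top_p", "top_k")
DEFAULT_EFFORT = "high"

# Assumption: these are the effort levels at or below `high`.
BETWEEN_TOOLS_EFFORTS = {"low", "medium", "high"}


def check_request(body: dict) -> list:
    """Hypothetical helper: list settings that break the rules for this model."""
    problems = [f"remove {name}" for name in UNSUPPORTED_PARAMS if name in body]

    thinking_type = body.get("thinking", {}).get("type")
    # Assumption: effort is sent as output_config.effort.
    effort = body.get("output_config", {}).get("effort", DEFAULT_EFFORT)

    if thinking_type == "disabled":
        problems.append('use thinking type "between_tools" instead of "disabled"')
    if thinking_type == "between_tools" and effort not in BETWEEN_TOOLS_EFFORTS:
        problems.append('"between_tools" needs high effort or below')
    return problems


valid = {"model": "claude-sonnet-5-5", "thinking": {"type": "between_tools"}}
invalid = {"model": "claude-sonnet-5-5", "temperature": 0.2, "thinking": {"type": "disabled"}}

print(check_request(valid))         # []
print(len(check_request(invalid)))  # 2
```

Returning every problem at once, rather than raising on the first, makes it easier to fix an existing request body in one pass.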

## Resources

<CardGroup cols={3}>
  <Card title="Migrate to Claude Sonnet 5.6" icon="arrows-left-right" href="https://platform.claude.com/docs/en/models/sonnet-5-6/migration-guide#migrating-from-claude-sonnet-5-5">
    What changes when moving from Claude Sonnet 5.5 to Claude Sonnet 5.6.
  </Card>

  <Card title="Claude Sonnet 5.6" icon="arrow-right" href="https://platform.claude.com/docs/en/models/sonnet-5-6/overview">
    The current Sonnet model: overview, specs, and resources.
  </Card>

  <Card title="Prompting Claude Sonnet 5.5" icon="lightbulb" href="https://platform.claude.com/docs/en/build-with-claude/prompt-engineering/prompting-claude-sonnet-5-5">
    Behavioral differences and prompting patterns specific to Claude Sonnet 5.5.
  </Card>

  <Card title="Effort" icon="sliders" href="https://platform.claude.com/docs/en/build-with-claude/effort">
    The control for thinking depth, latency, and cost. Choose a level for each workload.
  </Card>

  <Card title="Adaptive thinking" icon="brain" href="https://platform.claude.com/docs/en/build-with-claude/thinking/adaptive">
    How adaptive thinking works, and how to steer it with effort and prompts.
  </Card>
</CardGroup>

## Reference

<CardGroup cols={3}>
  <Card title="System prompt" icon="text" href="https://platform.claude.com/docs/en/release-notes/system-prompts/claude-sonnet-5-5">
    The system prompt Claude Sonnet 5.5 uses on claude.ai and the Claude apps.
  </Card>

  <Card title="System card" icon="file" href="https://www.anthropic.com/document/claude-sonnet-5-5-system-card">
    Safety evaluations and deployment decisions for Claude Sonnet 5.5.
  </Card>

  <Card title="Pricing" icon="coins" href="https://platform.claude.com/docs/en/about-claude/pricing">
    Full price list, including batch discounts and prompt caching rates.
  </Card>

  <Card title="Model IDs and versioning" icon="fingerprint" href="https://platform.claude.com/docs/en/about-claude/models/model-ids-and-versions">
    How model IDs, aliases, and pinned snapshots work.
  </Card>

  <Card title="Model deprecations" icon="clock" href="https://platform.claude.com/docs/en/about-claude/model-deprecations">
    Lifecycle status and retirement commitments for every Claude model.
  </Card>
</CardGroup>
